# fakechat

A simple UI for testing the channel contract without an external service.
Open a browser and type: messages go to your Claude Code session, and
replies come back to the page.

## Setup

The install step is a Claude Code command, so run `claude` to start a session first.

Install the plugin:

```
/plugin install fakechat@claude-plugins-official
```

**Relaunch with the channel flag.** The server won't connect without it. Exit your session and start a new one:

```sh
claude --channels plugin:fakechat@claude-plugins-official
```

The server prints the URL to stderr on startup:

```
fakechat: http://localhost:8787
```

Open it. Type. The assistant replies in-thread.

Set `FAKECHAT_PORT` to change the port.
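
For example, here is a minimal sketch of a launcher that sets the port for one session. It assumes the server inherits `FAKECHAT_PORT` from the environment `claude` starts in, and the name `fakechat_start` is hypothetical.

```sh
# Hypothetical helper: relaunch with the channel flag on a chosen port.
# Assumption: the fakechat server inherits FAKECHAT_PORT from this process.
fakechat_start() {
  # Use 8787, the port in the startup URL, when no argument is given.
  FAKECHAT_PORT="${1:-8787}" claude --channels plugin:fakechat@claude-plugins-official
}
```

With that assumption, `fakechat_start 9000` should make the server print `http://localhost:9000`.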

## Tools

| Tool | Purpose |
| --- | --- |
| `reply` | Send a message to the UI. Takes `text`, plus optional `reply_to` (message ID) and `files` (absolute path, 50MB limit). The attachment shows as `[filename]` under the text. |
| `edit_message` | Edit a previously sent message in place. |
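
The constraints on `files` can be checked before asking for an attachment. This is a sketch, not the server's own validation: the name `check_attachment` is hypothetical.

```sh
# Hypothetical helper: succeed only if $1 looks acceptable for `files`.
check_attachment() {
  # The path must be absolute, i.e. start with a slash.
  case "$1" in
    /*) ;;
    *) echo "not an absolute path: $1" >&2; return 1 ;;
  esac

  # The path must point to an existing regular file.
  [ -f "$1" ] || { echo "no such file: $1" >&2; return 1; }

  # Arithmetic expansion drops the padding some wc builds print.
  size=$(( $(wc -c < "$1") ))

  # Stay within 50MB: this helper rejects anything over 50,000,000 bytes.
  [ "$size" -le 50000000 ] || { echo "too large: $size bytes" >&2; return 1; }
}
```

The decimal reading of 50MB is the stricter one, so a file that passes here also fits if the server counts 50 × 1024 × 1024 bytes.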

Inbound images and files are saved to `~/.claude/channels/fakechat/inbox/`, and
the saved path is included in the notification. Outbound files are copied to
`outbox/` and served over HTTP.
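
To confirm an upload landed, you can look up the newest file in the inbox and compare it with the path in the notification. A minimal sketch, assuming the inbox is a flat directory whose filenames contain no newlines; the name `latest_inbound` is hypothetical.

```sh
# Hypothetical helper: print the path of the most recently modified inbox entry.
# Assumption: the inbox is flat and filenames contain no newlines.
latest_inbound() {
  # Default to the fakechat inbox; accept another directory as $1.
  dir="${1:-$HOME/.claude/channels/fakechat/inbox}"

  # ls -t sorts by modification time, newest first.
  newest=$(ls -t "$dir" 2>/dev/null | head -n 1)

  # Fail when the directory is missing or empty.
  [ -n "$newest" ] || return 1
  printf '%s/%s\n' "$dir" "$newest"
}
```

Run `latest_inbound` right after sending a file from the browser.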

## Not a real channel

There's no history, no search, no `access.json`, and no skill. It runs in a
single browser tab and starts fresh on every reload. This is a dev tool, not a
messaging bridge.
